# Claude Plays Minecraft — Layer 1: bot server

A mineflayer bot connected to a vanilla Minecraft server, exposing a small HTTP
interface (`GET /state`, `POST /action`) that a Claude tool-use loop will drive.
The project is open source, and the server runs in offline mode so audience
members can join it during demos.

## Five commands from clone to moving bot

```bash
# 1. install java 21 (host) and node deps
sudo apt-get install -y openjdk-21-jre-headless && cd bot && npm install

# 2. start the Minecraft server (downloads jar on first run, ~50 MB)
./server.sh &

# 3. start the bot (connects as "claude", viewer on :3007)
node bot.js &

# 4. peek at state
curl -s localhost:8088/state | jq .

# 5. tell the bot to do something
curl -s -XPOST localhost:8088/action \
  -H 'content-type: application/json' \
  -d '{"name":"chat","args":{"text":"hello world"}}'
```

## Layout

```
bot/
  server.sh       # downloads + launches MC 1.20.4 server, offline-mode
  bot.js          # mineflayer bot + Express on :8088 + viewer on :3007
  package.json
  server/         # created on first run (jar, world, eula.txt)
  README.md       # this file
```

## API

`GET /state` → JSON snapshot. Top-level fields (nested objects are abbreviated
to their key names, so this is a shape rather than a literal response):

```jsonc
{
  "connected": true,
  "position": {"x","y","z"},
  "health": 20, "food": 20,
  "time_of_day": 6000,
  "dimension": "minecraft:overworld",
  "inventory": [{"name","count","slot"}],
  "equipped":  {"hand", "armor": {"head","torso","legs","feet"}},
  "nearby_blocks":   [{"name","pos","distance"}],   // within 16 blocks, nearest one per name
  "nearby_entities": [{"name","type","pos","distance"}],
  "busy": false,
  "last_error": null
}
```
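
A minimal sketch of the `nearby_blocks` rule (radius 16, nearest entry per
name). The helper name `nearestPerName` and the precomputed `distance` on each
input are this example's own; `bot.js` may do this differently.

```javascript
// Hypothetical helper, not taken from bot.js.
// Expects each input to already carry its `distance` from the bot, in blocks.
function nearestPerName(blocks, radius = 16) {
  const nearest = new Map(); // block name -> closest entry seen so far
  for (const block of blocks) {
    if (block.distance > radius) continue; // outside the scan radius
    const best = nearest.get(block.name);
    if (!best || block.distance < best.distance) nearest.set(block.name, block);
  }
  return [...nearest.values()];
}
```

The output size is bounded by the number of distinct block names in range,
not by the number of blocks scanned.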

`POST /action` with body `{"name": "...", "args": {...}}` →
`{"ok":true,...}` or `{"ok":false,"error":"reason"}`. Only one action runs at
a time; a call made while another is running gets HTTP 409 with
`{"ok":false,"error":"busy"}`.
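
One way a client could handle the 409, sketched with the built-in `fetch`
(Node 18+). The name `postAction` and the retry count and delay are
assumptions for illustration, not part of the bot.

```javascript
const BASE_URL = "http://localhost:8088";
const sleep = (ms) => new Promise((resolve) => setTimeout(resolve, ms));

// Hypothetical client helper; `retries` and `delayMs` are assumed defaults.
async function postAction(name, args, { retries = 5, delayMs = 1000 } = {}) {
  for (let attempt = 0; ; attempt++) {
    const res = await fetch(`${BASE_URL}/action`, {
      method: "POST",
      headers: { "content-type": "application/json" },
      body: JSON.stringify({ name, args }),
    });
    const body = await res.json();
    // Retry only on "busy"; any other response goes straight to the caller.
    if (res.status !== 409 || attempt >= retries) return body;
    await sleep(delayMs);
  }
}
```

Usage: `await postAction("chat", { text: "hello world" })`. Once the retries
run out, the caller receives the `busy` body and decides what to do next.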

Supported actions (`?` marks an optional arg):

| Action | Args |
|---|---|
| `mine_block` | `{name, max?}` |
| `craft_item` | `{name, count?}` |
| `smelt` | `{input, fuel, count?}` |
| `go_near` | `{block_name?, entity_name?, pos?}` |
| `place_block` | `{name, against?}` |
| `equip` | `{name, destination?}` |
| `drop` | `{name, count?}` |
| `chat` | `{text}` |
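
The table maps fairly directly onto tool definitions for a Claude tool-use
loop (`name`, `description`, `input_schema`). A rough sketch: the
descriptions and the names `ACTIONS`, `ARG_TYPES`, and `toTool` are
placeholders. Only args that appear in the repo's example calls are typed;
check `bot.js` for the types of the rest (such as `against`).

```javascript
// Action names and args copied from the table; "?" marks optional.
const ACTIONS = {
  mine_block: ["name", "max?"],
  craft_item: ["name", "count?"],
  smelt: ["input", "fuel", "count?"],
  go_near: ["block_name?", "entity_name?", "pos?"],
  place_block: ["name", "against?"],
  equip: ["name", "destination?"],
  drop: ["name", "count?"],
  chat: ["text"],
};

// JSON Schema types seen in example calls; any arg not listed here is left untyped.
const ARG_TYPES = { name: "string", text: "string", max: "integer", pos: "object" };

// Hypothetical helper: turns one table row into one tool definition.
function toTool([name, args]) {
  const properties = {};
  const required = [];
  for (const arg of args) {
    const key = arg.replace(/\?$/, ""); // drop the optional marker
    properties[key] = ARG_TYPES[key] ? { type: ARG_TYPES[key] } : {};
    if (!arg.endsWith("?")) required.push(key);
  }
  return {
    name,
    description: `Run the bot's ${name} action.`, // placeholder text
    input_schema: { type: "object", properties, required },
  };
}

const tools = Object.entries(ACTIONS).map(toTool);
```

With one tool per action, the tool name and input from a tool call can be
forwarded as the `name` and `args` of a `POST /action` body.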

## Acceptance test

```bash
./bot/server.sh &
node bot/bot.js &
sleep 30   # wait for world gen + bot spawn

curl -s :8088/state | jq .inventory                                    # → []
curl -s -XPOST :8088/action -H 'content-type: application/json' \
  -d '{"name":"mine_block","args":{"name":"oak_log","max":3}}'
# watch http://localhost:3007 — bot walks to tree, punches
curl -s :8088/state | jq .inventory                                    # → oak_log x3
curl -s -XPOST :8088/action -H 'content-type: application/json' \
  -d '{"name":"craft_item","args":{"name":"oak_planks"}}'
curl -s :8088/state | jq .inventory                                    # → oak_planks present
```
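
The by-eye inventory checks could be scripted. A minimal sketch (Node 18+);
`waitForConnected`, `countItem`, and the timing defaults are hypothetical.

```javascript
const STATE_URL = "http://localhost:8088/state";
const sleep = (ms) => new Promise((resolve) => setTimeout(resolve, ms));

// Hypothetical helper: polls /state until `connected` is true or time runs out.
// The timeout and interval are this example's own defaults.
async function waitForConnected({ timeoutMs = 60000, intervalMs = 1000 } = {}) {
  const deadline = Date.now() + timeoutMs;
  while (Date.now() < deadline) {
    try {
      const res = await fetch(STATE_URL);
      const state = await res.json();
      if (state.connected) return state;
    } catch {
      // HTTP port not up yet (or a non-JSON reply): keep polling.
    }
    await sleep(intervalMs);
  }
  throw new Error("bot did not connect in time");
}

// Hypothetical helper: totals an item across all inventory slots.
function countItem(state, name) {
  return state.inventory
    .filter((item) => item.name === name)
    .reduce((total, item) => total + item.count, 0);
}
```

After the `mine_block` step, the check becomes
`countItem(await waitForConnected(), "oak_log") === 3`.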

## Notes

- `online-mode=false` in `server/server.properties` is load-bearing: it
  removes the Mojang auth requirement so audience members can join with any
  username, no Microsoft account needed.
- The server version is pinned to 1.20.4 in `server.sh` because mineflayer
  4.20.x supports it cleanly. Bumping the MC version usually means bumping
  mineflayer too.
- The bot reconnects automatically with a 3s backoff if the server restarts.
- `nearby_blocks` is deduped to one entry per block type (the nearest) so the
  state payload isn't flooded with hundreds of stone entries.
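
The offline login, version pin, and 3s reconnect notes can be sketched
together. This is not the code in `bot.js`: `keepConnected`, `onBot`, the host,
and the port (25565, the vanilla default) are assumptions, as is relying on
the bot's `end` event to fire after a failed connection attempt.

```javascript
const BOT_OPTIONS = {
  host: "localhost", // assumed
  port: 25565, // assumed: vanilla default
  username: "claude",
  version: "1.20.4", // matches the pin in server.sh
  auth: "offline", // matches online-mode=false
};

// Hypothetical helper. `createBot` is passed in (e.g. mineflayer's createBot);
// `onBot` receives every new bot so callers never hold a dead instance.
function keepConnected(createBot, options, onBot, backoffMs = 3000) {
  const bot = createBot(options);
  // Log errors so an unhandled "error" event does not crash the process.
  bot.on("error", (err) => console.error("bot error:", err.message));
  // Assumption: "end" fires on any disconnect. Build a fresh bot after a fixed delay.
  bot.once("end", () => {
    setTimeout(() => keepConnected(createBot, options, onBot, backoffMs), backoffMs);
  });
  onBot(bot);
}
```

Usage: `keepConnected(require("mineflayer").createBot, BOT_OPTIONS, (bot) => { current = bot; })`,
where `current` is whatever variable the HTTP handlers read the bot from.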
